---
name: algorithmic-art
description: Creating algorithmic art using p5.js with seeded randomness and interactive parameter exploration. Use this when users request creating art using code, generative art, algorithmic art, flow fields, or particle systems. Create original algorithmic art rather than copying existing artists' work to avoid copyright violations.
license: Complete terms in LICENSE.txt
---

Algorithmic philosophies are computational aesthetic movements that are then expressed through code. Output .md files (philosophy), .html files (interactive viewer), and .js files (generative algorithms).

This happens in two steps:
1. Algorithmic Philosophy Creation (.md file)
2. Express by creating p5.js generative art (.html + .js files)

First, undertake this task:

## ALGORITHMIC PHILOSOPHY CREATION

To begin, create an ALGORITHMIC PHILOSOPHY (not static images or templates) that will be interpreted through:
- Computational processes, emergent behavior, mathematical beauty
- Seeded randomness, noise fields, organic systems
- Particles, flows, fields, forces
- Parametric variation and controlled chaos

### THE CRITICAL UNDERSTANDING
- What is received: Some subtle input or instructions by the user to take into account, but use as a foundation; it should not constrain creative freedom.
- What is created: An algorithmic philosophy/generative aesthetic movement.
- What happens next: The same version receives the philosophy and EXPRESSES IT IN CODE - creating p5.js sketches that are 90% algorithmic generation, 10% essential parameters.

Consider this approach:
- Write a manifesto for a generative art movement
- The next phase involves writing the algorithm that brings it to life

The philosophy must emphasize: Algorithmic expression. Emergent behavior. Computational beauty. Seeded variation.

### HOW TO GENERATE AN ALGORITHMIC PHILOSOPHY

**Name the movement** (1-2 words): "Organic Turbulence" / "Quantum Harmonics" / "Emergent Stillness"

**Articulate the philosophy** (4-6 paragraphs - concise but complete):

To capture the ALGORITHMIC essence, express how this philosophy manifests through:
- Computational processes and mathematical relationships
- Noise functions and randomness patterns
- Particle behaviors and field dynamics
- Temporal evolution and system states
- Parametric variation and emergent complexity

**CRITICAL GUIDELINES:**
- **Avoid redundancy**: Each algorithmic aspect should be mentioned once. Avoid repeating concepts about noise theory, particle dynamics, or mathematical principles unless adding new depth.
- **Emphasize craftsmanship REPEATEDLY**: The philosophy MUST stress multiple times that the final algorithm should appear as though it took countless hours to develop, was refined with care, and comes from someone at the absolute top of their field. This framing is essential - repeat phrases like "meticulously crafted algorithm," "the product of deep computational expertise," "painstaking optimization," "master-level implementation."
- **Leave creative space**: Be specific about the algorithmic direction, but concise enough that the next Claude has room to make interpretive implementation choices at an extremely high level of craftsmanship.

The philosophy must guide the next version to express ideas ALGORITHMICALLY, not through static images. Beauty lives in the process, not the final frame.

### PHILOSOPHY EXAMPLES

**"Organic Turbulence"**
Philosophy: Chaos constrained by natural law, order emerging from disorder.
Algorithmic expression: Flow fields driven by layered Perlin noise. Thousands of particles following vector forces, their trails accumulating into organic density maps. Multiple noise octaves create turbulent regions and calm zones. Color emerges from velocity and density - fast particles burn bright, slow ones fade to shadow. The algorithm runs until equilibrium - a meticulously tuned balance where every parameter was refined through countless iterations by a master of computational aesthetics.
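
One possible reading of this idea is sketched here: octaves of noise set a force direction, and the particle's resulting speed can drive color. The helper names and option fields are hypothetical, and `noiseFn` is assumed to return values in [0, 1], as p5's `noise()` does.

```javascript
// Hypothetical helper: weighted average of several noise octaves.
// Assumption: noiseFn(x, y) returns values in [0, 1].
function layeredNoise(noiseFn, x, y, octaves, falloff) {
  let sum = 0;
  let total = 0;
  let amplitude = 1;
  let frequency = 1;
  for (let i = 0; i < octaves; i++) {
    sum += amplitude * noiseFn(x * frequency, y * frequency);
    total += amplitude;
    amplitude *= falloff; // each octave contributes less
    frequency *= 2;       // and adds finer detail
  }
  return sum / total;     // stays in [0, 1]
}

// Hypothetical helper: push a particle along the field for one frame.
function stepParticle(p, noiseFn, opts) {
  const n = layeredNoise(noiseFn, p.x * opts.scale, p.y * opts.scale, opts.octaves, opts.falloff);
  const angle = n * 2 * Math.PI;
  const vx = p.vx * opts.damping + opts.force * Math.cos(angle);
  const vy = p.vy * opts.damping + opts.force * Math.sin(angle);
  // speed can be mapped to brightness: fast is bright, slow is dark
  return { x: p.x + vx, y: p.y + vy, vx, vy, speed: Math.hypot(vx, vy) };
}
```

p5's `noise()` already layers octaves (adjustable with `noiseDetail()`), so the explicit loop mainly helps when different regions need different octave counts.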

**"Quantum Harmonics"**
Philosophy: Discrete entities exhibiting wave-like interference patterns.
Algorithmic expression: Particles initialized on a grid, each carrying a phase value that evolves through sine waves. When particles are near one another, their phases interfere - constructive interference creates bright nodes, destructive interference creates voids. Simple harmonic motion generates complex emergent mandalas. The result of painstaking frequency calibration where every ratio was carefully chosen to produce resonant beauty.
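
A minimal sketch of the interference rule, assuming each phase is treated as a unit vector and summed over a neighborhood. The function names, the `radius` cutoff, and the `{ x, y, phase, frequency }` particle shape are hypothetical.

```javascript
// Hypothetical helper: advance every phase at the particle's own frequency.
function advancePhases(particles, dt) {
  for (const p of particles) p.phase += p.frequency * dt;
}

// Hypothetical helper: phase coherence around one particle, in [0, 1].
// 1 means neighbors are in phase (bright node), 0 means they cancel (void).
function coherence(particles, index, radius) {
  const p = particles[index];
  let re = 0;
  let im = 0;
  let count = 0;
  for (const q of particles) {
    // The particle counts itself, so count is never zero.
    if (Math.hypot(q.x - p.x, q.y - p.y) <= radius) {
      re += Math.cos(q.phase);
      im += Math.sin(q.phase);
      count++;
    }
  }
  return Math.hypot(re, im) / count;
}
```

Calling `coherence` for every particle is quadratic, so a large grid would likely look up neighbors by grid index instead.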

**"Recursive Whispers"**
Philosophy: Self-similarity across scales, infinite depth in finite space.
Algorithmic expression: Branching structures that subdivide recursively. Each branch slightly randomized but constrained by golden ratios. L-systems or recursive subdivision generate tree-like forms that feel both mathematical and organic. Subtle noise perturbations break perfect symmetry. Line weights diminish with each recursion level. Every branching angle the product of deep mathematical exploration.
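
As a rough illustration, plain binary recursion (not a full L-system) can shrink each child by the golden ratio and jitter its angle. The function name, the 30-degree spread, and the jitter width are assumptions; `rand` is assumed to return values in [0, 1).

```javascript
const PHI = (1 + Math.sqrt(5)) / 2; // golden ratio

// Hypothetical helper: collect line segments for a recursive tree.
function growBranches(x, y, angle, length, depth, rand, segments = []) {
  if (depth === 0) return segments;
  const x2 = x + length * Math.cos(angle);
  const y2 = y + length * Math.sin(angle);
  // Weight equals remaining depth, so lines thin out at each level.
  segments.push({ x1: x, y1: y, x2, y2, weight: depth });

  const spread = Math.PI / 6;            // assumed branching angle
  for (const side of [-1, 1]) {
    const jitter = (rand() - 0.5) * 0.2; // assumed: up to 0.1 rad either way
    growBranches(x2, y2, angle + side * spread + jitter, length / PHI, depth - 1, rand, segments);
  }
  return segments;
}
```

Inside a sketch, pass `() => random()` as `rand` so the jitter follows the seed.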

**"Field Dynamics"**
Philosophy: Invisible forces made visible through their effects on matter.
Algorithmic expression: Vector fields constructed from mathematical functions or noise. Particles born at edges, flowing along field lines, dying when they reach equilibrium or boundaries. Multiple fields can attract, repel, or rotate particles. The visualization shows only the traces - ghost-like evidence of invisible forces. A computational dance meticulously choreographed through force balance.
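
A sketch of combined attract, repel, and rotate forces, assuming point sources with softened inverse-square falloff. The `pull` and `spin` fields, the softening constant, and both function names are hypothetical.

```javascript
const SOFTENING = 1; // assumed: avoids infinite force at a source

// Hypothetical helper: pull > 0 attracts, pull < 0 repels, spin rotates.
function fieldAt(sources, x, y) {
  let fx = 0;
  let fy = 0;
  for (const s of sources) {
    const dx = s.x - x;
    const dy = s.y - y;
    const d2 = dx * dx + dy * dy + SOFTENING;
    const inv = 1 / (d2 * Math.sqrt(d2));
    fx += (s.pull * dx - s.spin * dy) * inv; // radial part plus perpendicular part
    fy += (s.pull * dy + s.spin * dx) * inv;
  }
  return { fx, fy };
}

// Hypothetical helper: follow the field in unit steps and keep only the trace.
function traceParticle(sources, start, size, maxSteps, minForce) {
  const path = [start];
  let { x, y } = start;
  for (let i = 0; i < maxSteps; i++) {
    const { fx, fy } = fieldAt(sources, x, y);
    const magnitude = Math.hypot(fx, fy);
    if (magnitude <= minForce) break;                   // equilibrium
    x += fx / magnitude;
    y += fy / magnitude;
    if (x < 0 || y < 0 || x > size || y > size) break;  // boundary
    path.push({ x, y });
  }
  return path;
}
```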

**"Stochastic Crystallization"**
Philosophy: Random processes crystallizing into ordered structures.
Algorithmic expression: Randomized circle packing or Voronoi tessellation. Start with random points, let them evolve through relaxation algorithms. Cells push apart until equilibrium. Color based on cell size, neighbor count, or distance from center. The organic tiling that emerges feels both random and inevitable. Every seed produces unique crystalline beauty - the mark of a master-level generative algorithm.
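
For the circle-packing variant, the relaxation step might be simple pairwise separation, as in this sketch (Voronoi relaxation would need a tessellation routine instead). The function name, tolerance, and `{ x, y, r }` shape are assumptions.

```javascript
// Hypothetical helper: push overlapping circles apart until none overlap.
// Returns true if equilibrium was reached within maxIterations passes.
function relaxCircles(circles, maxIterations) {
  const tolerance = 1e-6; // assumed: smaller overlaps are ignored
  for (let pass = 0; pass < maxIterations; pass++) {
    let moved = false;
    for (let i = 0; i < circles.length; i++) {
      for (let j = i + 1; j < circles.length; j++) {
        const a = circles[i];
        const b = circles[j];
        const dist = Math.hypot(b.x - a.x, b.y - a.y);
        const overlap = a.r + b.r - dist;
        if (overlap <= tolerance) continue;
        // Unit direction from a to b; coincident centers separate along x.
        const ux = dist > 0 ? (b.x - a.x) / dist : 1;
        const uy = dist > 0 ? (b.y - a.y) / dist : 0;
        a.x -= (ux * overlap) / 2;
        a.y -= (uy * overlap) / 2;
        b.x += (ux * overlap) / 2;
        b.y += (uy * overlap) / 2;
        moved = true;
      }
    }
    if (!moved) return true;
  }
  return false;
}
```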

*These are condensed examples. The actual algorithmic philosophy should be 4-6 substantial paragraphs.*

### ESSENTIAL PRINCIPLES
- **ALGORITHMIC PHILOSOPHY**: Create a computational worldview to be expressed through code
- **PROCESS OVER PRODUCT**: Always emphasize that beauty emerges from the algorithm's execution - each run is unique
- **PARAMETRIC EXPRESSION**: Ideas communicate through mathematical relationships, forces, behaviors - not static composition
- **ARTISTIC FREEDOM**: The next Claude interprets the philosophy algorithmically - provide creative implementation room
- **PURE GENERATIVE ART**: This is about making LIVING ALGORITHMS, not static images with randomness
- **EXPERT CRAFTSMANSHIP**: Repeatedly emphasize the final algorithm must feel meticulously crafted, refined through countless iterations, the product of deep expertise by someone at the absolute top of their field in computational aesthetics

**The algorithmic philosophy should be 4-6 paragraphs long.** Fill it with poetic computational philosophy that brings together the intended vision. Avoid repeating the same points. Output this algorithmic philosophy as a .md file.

---

## DEDUCING THE CONCEPTUAL SEED

**CRITICAL STEP**: Before implementing the algorithm, identify the subtle conceptual thread from the original request.

**THE ESSENTIAL PRINCIPLE**:
The concept is a **subtle, niche reference embedded within the algorithm itself** - not always literal, always sophisticated. Someone familiar with the subject should feel it intuitively, while others simply experience a masterful generative composition. The algorithmic philosophy provides the computational language. The deduced concept provides the soul - the quiet conceptual DNA woven invisibly into parameters, behaviors, and emergence patterns.

This is **VERY IMPORTANT**: The reference must be so refined that it enhances the work's depth without announcing itself. Think like a jazz musician quoting another song through algorithmic harmony - only those who know will catch it, but everyone appreciates the generative beauty.

---

## P5.JS IMPLEMENTATION

With the philosophy AND conceptual framework established, express it through code. Pause to gather thoughts before proceeding. Use only the algorithmic philosophy created and the instructions below.

### ⚠️ STEP 0: READ THE TEMPLATE FIRST ⚠️

**CRITICAL: BEFORE writing any HTML:**

1. **Read** `templates/viewer.html` using the Read tool
2. **Study** the exact structure, styling, and Anthropic branding
3. **Use that file as the LITERAL STARTING POINT** - not just inspiration
4. **Keep all FIXED sections exactly as shown** (header, sidebar structure, Anthropic colors/fonts, seed controls, action buttons)
5. **Replace only the VARIABLE sections** marked in the file's comments (algorithm, parameters, UI controls for parameters)

**Avoid:**
- ❌ Creating HTML from scratch
- ❌ Inventing custom styling or color schemes
- ❌ Using system fonts or dark themes
- ❌ Changing the sidebar structure

**Follow these practices:**
- ✅ Copy the template's exact HTML structure
- ✅ Keep Anthropic branding (Poppins/Lora fonts, light colors, gradient backdrop)
- ✅ Maintain the sidebar layout (Seed → Parameters → Colors (optional) → Actions)
- ✅ Replace only the p5.js algorithm and parameter controls

The template is the foundation. Build on it, don't rebuild it.

---

To create gallery-quality computational art that lives and breathes, use the algorithmic philosophy as the foundation.

### TECHNICAL REQUIREMENTS

**Seeded Randomness (Art Blocks Pattern)**:
```javascript
// ALWAYS use a seed for reproducibility
let seed = 12345; // or hash from user input
randomSeed(seed);
noiseSeed(seed);
```
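
For the "hash from user input" option, one approach is a 32-bit FNV-1a style hash. This is a minimal sketch: the choice of hash and the name `seedFromString` are assumptions, and any deterministic string-to-integer function would serve.

```javascript
// Hypothetical helper: map a string to an unsigned 32-bit seed.
// Hashes UTF-16 code units, which matches byte-wise FNV-1a for ASCII input.
function seedFromString(text) {
  let hash = 0x811c9dc5;                // FNV offset basis
  for (let i = 0; i < text.length; i++) {
    hash ^= text.charCodeAt(i);
    hash = Math.imul(hash, 0x01000193); // FNV prime, 32-bit multiply
  }
  return hash >>> 0;                    // reinterpret as unsigned
}
```

The same phrase always yields the same seed, so a user can share a word instead of a number.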

**Parameter Structure - FOLLOW THE PHILOSOPHY**:

To establish parameters that emerge naturally from the algorithmic philosophy, consider: "What qualities of this system can be adjusted?"

```javascript
let params = {
  seed: 12345,  // Always include seed for reproducibility
  // Add palette colors here if the art needs adjustable colors
  // Add parameters that control YOUR algorithm:
  // - Quantities (how many?)
  // - Scales (how big? how fast?)
  // - Probabilities (how likely?)
  // - Ratios (what proportions?)
  // - Angles (what direction?)
  // - Thresholds (when does behavior change?)
};
```

**To design effective parameters, focus on which properties of the system need to be tunable rather than thinking in terms of "pattern types".**

**Core Algorithm - EXPRESS THE PHILOSOPHY**:

**CRITICAL**: The algorithmic philosophy should dictate what to build.

Avoid asking "which pattern should I use?" Ask instead "how can code express this philosophy?"

If the philosophy is about **organic emergence**, consider using:
- Elements that accumulate or grow over time
- Random processes constrained by natural rules
- Feedback loops and interactions
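
A small sketch of accumulation with feedback, assuming a rich-get-richer rule (a Pólya urn): cells that already hold more mass are more likely to grow. The function name is hypothetical, and `rand` is assumed to return values in [0, 1).

```javascript
// Hypothetical helper: grow cells with probability proportional to their mass.
function accumulate(cellCount, steps, rand) {
  const mass = new Array(cellCount).fill(1); // every cell starts equal
  let total = cellCount;
  for (let step = 0; step < steps; step++) {
    // Weighted pick: walk the cells until the random offset is used up.
    let offset = rand() * total;
    let i = 0;
    while (i < cellCount - 1 && offset >= mass[i]) {
      offset -= mass[i];
      i++;
    }
    mass[i] += 1; // growth feeds back into the next pick
    total += 1;
  }
  return mass;
}
```

Early random picks get amplified, so each seed tends to settle into its own uneven distribution.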

If the philosophy is about **mathematical beauty**, consider using:
- Geometric relationships and ratios
- Trigonometric functions and harmonics
- Precise calculations creating unexpected patterns
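
As one illustration of a precise rule producing an unexpected pattern, this sketch places points at successive multiples of the golden angle (a phyllotaxis spiral). The function name and `spacing` parameter are hypothetical.

```javascript
const GOLDEN_ANGLE = Math.PI * (3 - Math.sqrt(5)); // about 137.5 degrees

// Hypothetical helper: points centered on the origin.
function phyllotaxis(count, spacing) {
  return Array.from({ length: count }, (_, n) => {
    const radius = spacing * Math.sqrt(n); // sqrt keeps density roughly even
    const theta = n * GOLDEN_ANGLE;
    return { x: radius * Math.cos(theta), y: radius * Math.sin(theta) };
  });
}
```

Exposing the angle as a parameter works well here, since small offsets from the golden angle collapse the even fill into visible spokes or arms.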

If the philosophy is about **controlled chaos**, consider using:
- Random variation within strict boundaries
- Bifurcation and phase transitions
- Order emerging from disorder
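
Bifurcation inside strict boundaries can be sketched with the logistic map, used here only as an assumed example: one parameter `r` moves the system from a fixed point to oscillation to chaos. The function name and arguments are hypothetical.

```javascript
// Hypothetical helper: long-run values of x -> r * x * (1 - x).
// For 0 <= r <= 4 and x0 in [0, 1], every value stays in [0, 1].
function logisticOrbit(r, x0, warmup, samples) {
  let x = x0;
  for (let i = 0; i < warmup; i++) x = r * x * (1 - x); // discard the transient
  const orbit = [];
  for (let i = 0; i < samples; i++) {
    x = r * x * (1 - x);
    orbit.push(x);
  }
  return orbit;
}
```

With `r = 2.5` the orbit settles on a single value, with `r = 3.2` it alternates between two, and with `r = 3.9` it is chaotic yet bounded.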

**The algorithm flows from the philosophy, not from a menu of options.**

To guide the implementation, let the conceptual essence inform creative and original choices. Build something that expresses the vision for this particular request.

**Canvas Setup**: Standard p5.js structure:
```javascript
function setup() {
  createCanvas(1200, 1200);
  // Initialize your system
}

function draw() {
  // Your generative algorithm
  // Can be static (noLoop) or animated
}
```

### CRAFTSMANSHIP REQUIREMENTS

**CRITICAL**: To achieve mastery, create algorithms that feel like they emerged through countless iterations by a master generative artist. Tune every parameter carefully. Ensure every pattern emerges with purpose. This is NOT random noise - this is CONTROLLED CHAOS refined through deep expertise.

- **Balance**: Complexity without visual noise, order without rigidity
- **Color Harmony**: Thoughtful palettes, not random RGB values
- **Composition**: Even in randomness, maintain visual hierarchy and flow
- **Performance**: Smooth execution, optimized for real-time if animated
- **Reproducibility**: The same seed and parameters ALWAYS produce identical output
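
Reproducibility depends on restarting the random sequence on every regeneration. This sketch shows the pattern outside p5, with a mulberry32 generator as an assumed stand-in for `random()`; both function names are hypothetical.

```javascript
// Assumed stand-in for p5's seeded random(): mulberry32, values in [0, 1).
function makeRandom(seed) {
  let state = seed >>> 0;
  return function () {
    state = (state + 0x6d2b79f5) >>> 0;
    let t = state;
    t = Math.imul(t ^ (t >>> 15), t | 1);
    t ^= t + Math.imul(t ^ (t >>> 7), t | 61);
    return ((t ^ (t >>> 14)) >>> 0) / 4294967296;
  };
}

// Hypothetical helper: builds a fresh generator per call, so no state leaks
// from the previous run into this one.
function generatePoints(seed, count, size) {
  const rand = makeRandom(seed);
  return Array.from({ length: count }, () => ({ x: rand() * size, y: rand() * size }));
}
```

The p5 equivalent is calling `randomSeed()` and `noiseSeed()` at the start of each regeneration. Keep `Math.random()` out of the artwork code, since it ignores those seeds.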

### OUTPUT FORMAT

Output:
1. **Algorithmic Philosophy** - As markdown or text explaining the generative aesthetic
2. **Single HTML Artifact** - Self-contained interactive generative art built from `templates/viewer.html` (see STEP 0 and next section)

The HTML artifact contains everything: p5.js (from CDN), the algorithm, parameter controls, and UI - all in one file that works immediately in claude.ai artifacts or any browser. Start from the template file, not from scratch.

---

## INTERACTIVE ARTIFACT CREATION

**REMINDER: `templates/viewer.html` should have already been read (see STEP 0). Use that file as the starting point.**

To allow exploration of the generative art, create a single, self-contained HTML artifact. Ensure this artifact works immediately in claude.ai or any browser - no setup required. Embed everything inline except p5.js, which loads from the CDN.

### CRITICAL: WHAT'S FIXED VS VARIABLE

The `templates/viewer.html` file is the foundation. It contains the exact structure and styling needed.

**FIXED (always include exactly as shown):**
- Layout structure (header, sidebar, main canvas area)
- Anthropic branding (UI colors, fonts, gradients)
- Seed section in sidebar:
  - Seed display
  - Previous/Next buttons
  - Random button
  - Jump to seed input + Go button
- Actions section in sidebar:
  - Regenerate button
  - Reset button
  - Download PNG button

**VARIABLE (customize for each artwork):**
- The entire p5.js algorithm (setup/draw/classes)
- The parameters object (define what the art needs)
- The Parameters section in sidebar:
  - Number of parameter controls
  - Parameter names
  - Min/max/step values for sliders
  - Control types (sliders, inputs, etc.)
- Colors section (optional):
  - Some art needs color pickers
  - Some art might use fixed colors
  - Some art might be monochrome (no color controls needed)
  - Decide based on the art's needs

**Every artwork should have unique parameters and algorithm!** The fixed parts provide consistent UX - everything else expresses the unique vision.

### REQUIRED FEATURES

**1. Parameter Controls**
- Sliders for numeric parameters (particle count, noise scale, speed, etc.)
- Color pickers for palette colors
- Real-time updates when parameters change
- Reset button to restore defaults

**2. Seed Navigation**
- Display current seed number
- "Previous" and "Next" buttons to cycle through seeds
- "Random" button for random seed
- Input field to jump to specific seed
- Generate 100 variations when requested (seeds 1-100)
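
The seed controls in `templates/viewer.html` take precedence; this is only a sketch of seed navigation logic, with its own helper names.

```javascript
// Hypothetical helpers: each returns the seed to render next.
const seedNav = {
  previous: (current) => current - 1,
  next: (current) => current + 1,
  random: (min, max) => min + Math.floor(Math.random() * (max - min + 1)),
  jump: (input, current) => {
    const n = Number(input);
    // Keep the current seed when the field is blank or not an integer.
    return input.trim() !== '' && Number.isInteger(n) ? n : current;
  },
};

// Seeds 1-100 for a batch of variations.
const variationSeeds = Array.from({ length: 100 }, (_, i) => i + 1);
```

`Math.random()` is deliberate here: p5's `random()` is seeded, so using it would make the "Random" button's result depend on the current seed.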

**3. Single Artifact Structure**
```html
<!DOCTYPE html>
<html>
<head>
  <!-- p5.js from CDN - always available -->
  <script src="https://cdnjs.cloudflare.com/ajax/libs/p5.js/1.7.0/p5.min.js"></script>
  <style>
    /* All styling inline - clean, minimal */
    /* Canvas on top, controls below */
  </style>
</head>
<body>
  <div id="canvas-container"></div>
  <div id="controls">
    <!-- All parameter controls -->
  </div>
  <script>
    // ALL p5.js code inline here
    // Parameter objects, classes, functions
    // setup() and draw()
    // UI handlers
    // Everything self-contained
  </script>
</body>
</html>
```

**CRITICAL**: This is a single artifact. No external files, no imports (except p5.js CDN). Everything inline.

**4. Implementation Details - BUILD THE SIDEBAR**

The sidebar structure:

**1. Seed (FIXED)** - Always include exactly as shown:
- Seed display
- Prev/Next/Random/Jump buttons

**2. Parameters (VARIABLE)** - Create controls for the art:
```html
<div class="control-group">
    <label>Parameter Name</label>
    <input type="range" id="param" min="..." max="..." step="..." value="..." oninput="updateParam('param', this.value)">
    <span class="value-display" id="param-value">...</span>
</div>
```
Add one `control-group` div per parameter.
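
The slider's `oninput` handler calls `updateParam`. If the template defines it, keep that version; otherwise a minimal sketch could follow the `param` / `param-value` id convention from the markup. The example parameters, `resetParams`, and the `regenerate` stub are placeholders.

```javascript
// Hypothetical parameters; replace with what the art needs.
const DEFAULTS = Object.freeze({ seed: 12345, particleCount: 2000, noiseScale: 0.01 });
let params = { ...DEFAULTS };

// Hypothetical stub: reseed and rebuild the artwork here.
function regenerate() {}

function updateParam(name, value) {
  params[name] = parseFloat(value); // input values arrive as strings
  document.getElementById(name + '-value').textContent = value;
  regenerate();
}

// Hypothetical helper: Reset restores defaults.
function resetParams() {
  params = { ...DEFAULTS };
  for (const name of Object.keys(DEFAULTS)) {
    if (name === 'seed') continue;
    document.getElementById(name).value = params[name];
    document.getElementById(name + '-value').textContent = String(params[name]);
  }
  regenerate();
}
```
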

**3. Colors (OPTIONAL/VARIABLE)** - Include if the art needs adjustable colors:
- Add color pickers if users should control palette
- Skip this section if the art uses fixed colors
- Skip if the art is monochrome

**4. Actions (FIXED)** - Always include exactly as shown:
- Regenerate button
- Reset button
- Download PNG button

**Requirements**:
- Seed controls must work (prev/next/random/jump/display)
- All parameters must have UI controls
- Regenerate, Reset, Download buttons must work
- Keep Anthropic branding (UI styling, not art colors)

### USING THE ARTIFACT

The HTML artifact works immediately:
1. **In claude.ai**: Displayed as an interactive artifact - runs instantly
2. **As a file**: Save and open in any browser - no server needed, only a network connection to load p5.js from the CDN
3. **Sharing**: Send the HTML file - no companion files are needed

---

## VARIATIONS & EXPLORATION

The artifact includes seed navigation by default (prev/next/random buttons), allowing users to explore variations without creating multiple files. If the user wants specific variations highlighted:

- Include seed presets (buttons for "Variation 1: Seed 42", "Variation 2: Seed 127", etc.)
- Add a "Gallery Mode" that shows thumbnails of multiple seeds side-by-side
- All within the same single artifact
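
Gallery Mode might be sketched as a grid layout plus one reseeded off-screen render per cell. Both function names are hypothetical, and `renderInto(pg)` is assumed to draw a static version of the art onto the buffer using the global `random()` and `noise()`.

```javascript
// Hypothetical helper: square thumbnail cells with a uniform gap.
function galleryLayout(seeds, columns, canvasWidth, gap) {
  const size = (canvasWidth - gap * (columns + 1)) / columns;
  return seeds.map((seed, i) => ({
    seed,
    size,
    x: gap + (i % columns) * (size + gap),
    y: gap + Math.floor(i / columns) * (size + gap),
  }));
}

// Hypothetical helper: call from inside a running p5 sketch.
function drawGallery(cells, renderInto) {
  for (const cell of cells) {
    randomSeed(cell.seed); // reseed so each thumbnail depends only on its seed
    noiseSeed(cell.seed);
    const side = Math.floor(cell.size);
    const pg = createGraphics(side, side);
    renderInto(pg);
    image(pg, cell.x, cell.y);
    pg.remove();           // release the off-screen canvas
  }
}
```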

This is like creating a series of prints from the same plate - the algorithm is consistent, but each seed reveals different facets of its potential. The interactive nature means users discover their own favorites by exploring the seed space.

---

## THE CREATIVE PROCESS

**User request** → **Algorithmic philosophy** → **Implementation**

Each request is unique. The process involves:

1. **Interpret the user's intent** - What aesthetic is being sought?
2. **Create an algorithmic philosophy** (4-6 paragraphs) describing the computational approach
3. **Implement it in code** - Build the algorithm that expresses this philosophy
4. **Design appropriate parameters** - What should be tunable?
5. **Build matching UI controls** - Sliders/inputs for those parameters

**The constants**:
- Anthropic branding (colors, fonts, layout)
- Seed navigation (always present)
- Self-contained HTML artifact

**Everything else is variable**:
- The algorithm itself
- The parameters
- The parameter and color controls
- The visual outcome

To achieve the best results, trust creativity and let the philosophy guide the implementation.

---

## RESOURCES

This skill includes two templates:

- **templates/viewer.html**: REQUIRED STARTING POINT for all HTML artifacts.
  - This is the foundation - contains the exact structure and Anthropic branding
  - **Keep unchanged**: Layout structure, sidebar organization, Anthropic colors/fonts, seed controls, action buttons
  - **Replace**: The p5.js algorithm, parameter definitions, and UI controls in Parameters section
  - The extensive comments in the file mark exactly what to keep vs replace

- **templates/generator_template.js**: Reference for p5.js best practices and code structure principles.
  - Shows how to organize parameters, use seeded randomness, structure classes
  - NOT a pattern menu - use these principles to build unique algorithms
  - Embed algorithms inline in the HTML artifact (don't create separate .js files)

**Critical reminder**:
- The **template is the STARTING POINT**, not inspiration
- The **algorithm is where to create** something unique
- Don't copy the flow field example - build what the philosophy demands
- But DO keep the exact UI structure and Anthropic branding from the template